# Skills
Source: https://modelcontextprotocol.io/extensions/skills/overview

Discover and read Agent Skills from MCP servers

The [ext-skills repository](https://github.com/modelcontextprotocol/ext-skills)
contains the published specification for the official Skills extension
(`io.modelcontextprotocol/skills`). [SEP-2640](/seps/2640-skills-extension) is Final.

The [Skills Over MCP Working Group](/community/working-groups/skills-over-mcp)
maintains the extension. SDK and host support is still being implemented;
see the [client support matrix](/extensions/client-matrix) and
[implementations list](https://github.com/modelcontextprotocol/ext-skills/blob/main/docs/implementations.md)
for current coverage.

> [modelcontextprotocol/ext-skills](https://github.com/modelcontextprotocol/ext-skills)
>
> Specification and documentation for Skills over MCP.

The Skills extension allows MCP servers to expose workflow instructions and
supporting files to clients. Clients discover skills and retrieve their metadata
through the extension's methods, then read skill contents using the existing
Resources primitive.

A skill is a directory containing a `SKILL.md` file and optional supporting
files, following the [Agent Skills specification](https://agentskills.io/specification).
This extension defines how skills are discovered and retrieved over MCP.

Skills are useful for reusable workflows that combine several tools or require
supporting references, such as code review or document processing. Serving them
over MCP keeps those instructions with the service they describe. Clients can
discover available workflows from metadata and load instructions and supporting
files only when needed.

## User Interaction Model

Host applications determine how skills are exposed to the model and user. The
model can select a skill based on its name and description, or the user can select
one explicitly. The extension does not mandate a specific user interaction model.

Reading `SKILL.md` through `resources/read` does not itself activate a skill.
To load the skill, the host routes the read through its skill-loading path, which
verifies the content and applies any required user approval before loading it
into model context.

## Capabilities

Servers that support Skills **MUST** declare both the `resources` capability and
the `io.modelcontextprotocol/skills` extension in their
[`server/discover`](/specification/draft/server/discover) response:

```json theme={null}
{
  "capabilities": {
    "resources": {},
    "extensions": {
      "io.modelcontextprotocol/skills": {
        "directoryRead": true
      }
    }
  }
}
```

Servers that declare this extension **MUST** implement `skills/list` and
`skills/get`. Skill files are served through `resources/read`.

The optional `directoryRead` setting indicates support for
`resources/directory/read` and defaults to `false`. An empty extension object
indicates support without directory reading. Clients issue `skills/list` and
`skills/get` only after observing the server's declaration.
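
A minimal sketch of this check on the client side, assuming the `capabilities`
object has already been parsed from JSON. `SkillsSupport` and
`read_skills_support` are hypothetical names, and treating a missing `resources`
capability as "unsupported" is an assumption.

```python
from dataclasses import dataclass
from typing import Optional

SKILLS_EXTENSION = "io.modelcontextprotocol/skills"


@dataclass(frozen=True)
class SkillsSupport:
    """Hypothetical summary of what the server declared."""

    directory_read: bool


def read_skills_support(capabilities: dict) -> Optional[SkillsSupport]:
    """Hypothetical helper: return None when Skills is not declared."""
    settings = capabilities.get("extensions", {}).get(SKILLS_EXTENSION)
    # An empty object is a valid declaration, so compare with None
    # instead of testing truthiness.
    # Assumption: a server without `resources` is treated as unsupported.
    if settings is None or "resources" not in capabilities:
        return None
    # `directoryRead` defaults to false when omitted.
    return SkillsSupport(directory_read=settings.get("directoryRead") is True)
```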

> [!NOTE]
>
> These examples use protocol revision `2026-07-28` or later. For brevity, the
> request examples omit `_meta`. Every request **MUST** include the required
> [request metadata](/specification/draft/basic/index#_meta).

## Protocol Messages

### Listing Skills

To discover available skills, clients send a `skills/list` request. This
operation supports [pagination](/specification/draft/server/utilities/pagination)
and [caching](/specification/draft/server/utilities/caching).

**Request:**

```json theme={null}
{
  "jsonrpc": "2.0",
  "id": 1,
  "method": "skills/list",
  "params": {}
}
```

**Response:**

```json theme={null}
{
  "jsonrpc": "2.0",
  "id": 1,
  "result": {
    "resultType": "complete",
    "skills": [
      {
        "uri": "skill://code-review/SKILL.md",
        "frontmatter": {
          "name": "code-review",
          "description": "Review code using the team's checklist."
        },
        "resources": [
          {
            "uri": "skill://code-review/SKILL.md",
            "digest": "sha256:d2489d6c182e8df9c178563ff9f2eac7998a0c1bb1278c52a7fd5306e4259160",
            "size": 149
          },
          {
            "uri": "skill://code-review/references/checklist.md",
            "digest": "sha256:dbab2de7bf7db9cc95cb6ce681c3690b26184db39f75b958a0287ca6d9e24e20",
            "size": 65
          }
        ]
      }
    ],
    "ttlMs": 300000,
    "cacheScope": "public"
  }
}
```

Each entry contains:

| Field | Meaning |
| - | - |
| `uri` | The resource URI of the skill's `SKILL.md`. |
| `frontmatter` | All YAML frontmatter fields, unchanged, including `name` and `description`. |
| `resources` | The complete file manifest, or `"dynamic"` for generated content. |

A manifest **MUST** include `SKILL.md` and every supporting file, with each file's
URI, SHA-256 digest, and byte size. Each entry returned by `skills/list` is
complete; clients do not need to call `skills/get` for additional metadata.
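
One manifest record can be computed roughly as follows. `manifest_record` is a
hypothetical helper; the `sha256:` prefix followed by a hex digest mirrors the
listing above, and UTF-8 encoding of the sample text is an assumption.

```python
import hashlib


def manifest_record(uri: str, data: bytes) -> dict:
    """Hypothetical helper: describe one file from the exact bytes served."""
    return {
        "uri": uri,
        "digest": "sha256:" + hashlib.sha256(data).hexdigest(),
        # The size counts bytes, not characters.
        "size": len(data),
    }


# Assumption: the file is served as UTF-8 with a trailing newline.
checklist = "# Review checklist\n\nCheck correctness, tests, and compatibility.\n"
record = manifest_record(
    "skill://code-review/references/checklist.md", checklist.encode("utf-8")
)
print(record["size"])  # 65
```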

When a response includes `nextCursor`, clients pass it as `params.cursor` to
retrieve the next page. `skills/list` and `skills/get` results **MUST** include
`resultType: "complete"`, `ttlMs`, and `cacheScope`. The cache fields describe
freshness and sharing; they do not provide content integrity.
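
A sketch of the pagination loop, assuming a hypothetical `send(method, params)`
function that adds `_meta`, performs the request, and returns the `result`
object. `fake_send` and its pages are stand-ins for a real server.

```python
from typing import Callable, Iterator


def iter_skills(send: Callable[[str, dict], dict]) -> Iterator[dict]:
    """Hypothetical helper: yield every skill entry, one page at a time."""
    params: dict = {}
    while True:
        result = send("skills/list", params)
        yield from result["skills"]
        cursor = result.get("nextCursor")
        if cursor is None:  # No cursor means this was the last page.
            return
        params = {"cursor": cursor}  # Pass the cursor back unchanged.


# Hypothetical two-page server; entries are abbreviated to their URIs.
PAGES = {
    None: {"skills": [{"uri": "skill://a/SKILL.md"}], "nextCursor": "page-2"},
    "page-2": {"skills": [{"uri": "skill://b/SKILL.md"}]},
}


def fake_send(method: str, params: dict) -> dict:
    return PAGES[params.get("cursor")]


uris = [entry["uri"] for entry in iter_skills(fake_send)]
```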

Skill identity consists of the originating server's identity and the skill URI.
Names are labels and are not guaranteed to be unique. Hosts **MUST** preserve
both server identity and URI in registries, approvals, and caches. Servers
**SHOULD** use the `skill://` scheme, but **MAY** use another scheme.
Hosts **MUST NOT** identify a resource as a skill solely by its URI scheme.
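
One way to respect this identity rule is to key host state by the pair of server
and URI. In this sketch, `SkillId`, `register`, and the server labels `team-a`
and `team-b` are hypothetical.

```python
from dataclasses import dataclass


@dataclass(frozen=True)
class SkillId:
    """Hypothetical key: a skill is identified by server and URI, not name."""

    server: str
    uri: str


registry: dict = {}


def register(server: str, entry: dict) -> SkillId:
    """Store an entry under its full identity and return that identity."""
    skill_id = SkillId(server, entry["uri"])
    registry[skill_id] = entry
    return skill_id


# Two hypothetical servers publish the same name and URI without colliding.
entry = {"uri": "skill://code-review/SKILL.md", "frontmatter": {"name": "code-review"}}
first = register("team-a", entry)
second = register("team-b", entry)
```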

### Getting a Skill

To retrieve a skill entry by URI, clients send a `skills/get` request. The URI
may be supplied by a user, another skill, or server instructions.

**Request:**

```json theme={null}
{
  "jsonrpc": "2.0",
  "id": 2,
  "method": "skills/get",
  "params": {
    "uri": "skill://code-review/SKILL.md"
  }
}
```

The response contains a skill entry under `result.skill`, with the same shape
as an entry in `skills/list`, alongside `resultType: "complete"`, `ttlMs`,
and `cacheScope`. Clients can also use this method to refresh an existing entry.

Servers **MAY** return empty or partial listings, but **MUST** respond to
`skills/get` for every skill they serve. Hosts **MUST** support loading by URI,
including skills that do not appear in a listing.
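
A server-side sketch of a partial listing with complete lookup. The skill names,
`SERVED`, `LISTED`, the handler functions, and the error message text are
hypothetical; entries use `"dynamic"` resources only to stay short.

```python
CACHE_FIELDS = {"resultType": "complete", "ttlMs": 300000, "cacheScope": "public"}


def make_entry(name: str) -> dict:
    """Hypothetical helper: build a short entry without a manifest."""
    return {
        "uri": f"skill://{name}/SKILL.md",
        "frontmatter": {"name": name, "description": f"Example skill {name}."},
        "resources": "dynamic",
    }


# Every skill the server serves, and the subset it chooses to advertise.
SERVED = {e["uri"]: e for e in (make_entry("public"), make_entry("unlisted"))}
LISTED = ["skill://public/SKILL.md"]


def handle_list(request_id: int) -> dict:
    result = {**CACHE_FIELDS, "skills": [SERVED[uri] for uri in LISTED]}
    return {"jsonrpc": "2.0", "id": request_id, "result": result}


def handle_get(request_id: int, uri: str) -> dict:
    # Look up in SERVED, not LISTED, so unlisted skills still resolve.
    if uri not in SERVED:
        error = {"code": -32602, "message": "Unknown skill"}
        return {"jsonrpc": "2.0", "id": request_id, "error": error}
    result = {**CACHE_FIELDS, "skill": SERVED[uri]}
    return {"jsonrpc": "2.0", "id": request_id, "result": result}
```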

### Reading Skill Content

To retrieve skill instructions or supporting files, clients send a
[`resources/read`](/specification/draft/server/resources#reading-resources)
request. This example retrieves the `SKILL.md` from the listing above.

**Request:**

```json theme={null}
{
  "jsonrpc": "2.0",
  "id": 3,
  "method": "resources/read",
  "params": {
    "uri": "skill://code-review/SKILL.md"
  }
}
```

**Response:**

```json theme={null}
{
  "jsonrpc": "2.0",
  "id": 3,
  "result": {
    "resultType": "complete",
    "contents": [
      {
        "uri": "skill://code-review/SKILL.md",
        "mimeType": "text/markdown",
        "text": "---\nname: code-review\ndescription: Review code using the team's checklist.\n---\n\n# Code review\n\nRead `references/checklist.md`, then review the diff.\n"
      }
    ],
    "ttlMs": 300000,
    "cacheScope": "public"
  }
}
```

A `SKILL.md` file **MUST** begin with YAML frontmatter containing `name` and
`description`. The final segment of its parent directory's path **MUST** match
`name`.
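
A sketch of this check, assuming a YAML parser has already turned the frontmatter
into a dictionary. `has_valid_name` is a hypothetical helper, and it assumes the
URI needs no percent-decoding.

```python
SUFFIX = "/SKILL.md"


def has_valid_name(uri: str, frontmatter: dict) -> bool:
    """Hypothetical helper: required fields exist and `name` matches the directory."""
    if not uri.endswith(SUFFIX) or "description" not in frontmatter:
        return False
    directory = uri[: -len(SUFFIX)]
    # Take the text after the last slash. Assumption: no percent-encoding.
    last_segment = directory.rsplit("/", 1)[-1]
    return frontmatter.get("name") == last_segment
```

Splitting the string directly matters for `skill://code-review/SKILL.md`: a
generic URL parser reports `code-review` as the host rather than as part of the
path.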

Clients resolve relative references against the skill's root directory. In this
example, `references/checklist.md` resolves to
`skill://code-review/references/checklist.md`. The supporting file is retrieved
from the same server using `resources/read` and contains:

```markdown theme={null}
# Review checklist

Check correctness, tests, and compatibility.
```

Both example files end with a newline; their digests and sizes match the manifest.
Hosts **MUST NOT** retrieve files ahead of need, including on connection, listing,
or approval. Approval binds to the manifest without requiring file retrieval.
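
Resolving a relative reference against the skill root can be sketched as follows.
`resolve_reference` is a hypothetical helper, and rejecting absolute references
and paths that leave the root is an assumption made here for safety.

```python
import posixpath


def resolve_reference(skill_uri: str, reference: str) -> str:
    """Hypothetical helper: map a relative path to a URI under the skill root."""
    root = skill_uri.rsplit("/", 1)[0]  # Drop the trailing "SKILL.md".
    path = posixpath.normpath(reference)  # Collapse "." and ".." segments.
    # Assumption: absolute references and root escapes are refused.
    if "://" in reference or path.startswith("/") or path.split("/")[0] == "..":
        raise ValueError(f"reference leaves the skill root: {reference}")
    return root if path == "." else f"{root}/{path}"


resolved = resolve_reference("skill://code-review/SKILL.md", "references/checklist.md")
print(resolved)  # skill://code-review/references/checklist.md
```

The sketch avoids `urllib.parse.urljoin` because that function only resolves
relative references for schemes it recognizes, and `skill` is not one of them.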

### Reading Directories

To list a directory's direct children, clients send a `resources/directory/read`
request. This method is optional. Clients **MUST NOT** call it unless the server
declares `directoryRead: true`.

**Request:**

```json theme={null}
{
  "jsonrpc": "2.0",
  "id": 4,
  "method": "resources/directory/read",
  "params": {
    "uri": "skill://code-review/references"
  }
}
```

**Response:**

```json theme={null}
{
  "jsonrpc": "2.0",
  "id": 4,
  "result": {
    "resultType": "complete",
    "resources": [
      {
        "uri": "skill://code-review/references/checklist.md",
        "name": "checklist.md",
        "mimeType": "text/markdown"
      }
    ],
    "ttlMs": 300000,
    "cacheScope": "public"
  }
}
```

Directory URIs have no trailing slash. Child directories use
`mimeType: "inode/directory"`. Clients descend by issuing another request for
a child directory. Results support `cursor` / `nextCursor` pagination and
contain direct children only.
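
A sketch of a recursive descent, assuming a hypothetical `send(method, params)`
function that returns the `result` object and a server that declared
`directoryRead: true`. Sending `cursor` together with `uri` is an assumption, and
`TREE` is made-up data.

```python
from typing import Callable, Iterator


def walk_files(send: Callable[[str, dict], dict], uri: str) -> Iterator[str]:
    """Hypothetical helper: yield the URI of every file under a directory."""
    params = {"uri": uri}
    while True:
        result = send("resources/directory/read", params)
        for child in result["resources"]:
            if child.get("mimeType") == "inode/directory":
                # Results hold direct children only, so descend explicitly.
                yield from walk_files(send, child["uri"])
            else:
                yield child["uri"]
        cursor = result.get("nextCursor")
        if cursor is None:
            return
        # Assumption: the cursor is sent alongside the directory URI.
        params = {"uri": uri, "cursor": cursor}


# Hypothetical directory tree keyed by directory URI (no trailing slash).
TREE = {
    "skill://demo": [
        {"uri": "skill://demo/SKILL.md", "mimeType": "text/markdown"},
        {"uri": "skill://demo/references", "mimeType": "inode/directory"},
    ],
    "skill://demo/references": [
        {"uri": "skill://demo/references/notes.md", "mimeType": "text/markdown"},
    ],
}
files = list(walk_files(lambda m, p: {"resources": TREE[p["uri"]]}, "skill://demo"))
```

A production client would likely also bound recursion depth and the total number
of requests.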

For skills with a manifest, hosts **MAY** answer directory queries from that
manifest. Directory reading also supports dynamic skills and other resource
trees. Hosts **MUST NOT** treat a live directory result as extending the retained
manifest, and **MUST NOT** expose newly listed files as part of the skill. Access
to those files requires refreshing the entry and obtaining any required user approval.
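
A sketch of answering a directory query from the retained manifest, with no
request to the server. `children_from_manifest` is a hypothetical helper. Because
manifest records carry no MIME type, this version omits `mimeType` for files.

```python
def children_from_manifest(manifest: list, directory_uri: str) -> list:
    """Hypothetical helper: list direct children using only manifest URIs."""
    prefix = directory_uri + "/"  # Directory URIs have no trailing slash.
    children = {}
    for record in manifest:
        if not record["uri"].startswith(prefix):
            continue
        # Keep only the first segment below the directory.
        name, slash, _ = record["uri"][len(prefix):].partition("/")
        child = {"uri": prefix + name, "name": name}
        if slash:  # More path follows, so this child is a directory.
            child["mimeType"] = "inode/directory"
        children[name] = child
    return [children[name] for name in sorted(children)]


# Records are abbreviated to their URIs.
manifest = [
    {"uri": "skill://code-review/SKILL.md"},
    {"uri": "skill://code-review/references/checklist.md"},
]
root_children = children_from_manifest(manifest, "skill://code-review")
```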

## Message Flow

This diagram shows a host loading a skill that has a file manifest, after
server capabilities have been discovered. The host's MCP client sends the
protocol requests. Skill selection and user approval are host interactions.

```mermaid theme={null}
sequenceDiagram
    actor User
    participant Model
    participant Host
    participant Server

    opt Discover a catalog
        Host->>Server: skills/list
        Server-->>Host: Skill entries with frontmatter and manifests
        Host->>Model: Available skills and their origins
        Host->>User: Available skills and their origins
    end

    alt Model selects a skill
        Model->>Host: Load skill (server, URI)
    else User selects a skill
        User->>Host: Load skill (server, URI)
    end

    opt Host has only a URI
        Host->>Server: skills/get (URI)
        Server-->>Host: Skill entry or error
    end
    break Lookup failed
        Note over Host,Server: Stop loading (unknown skill: -32602)
    end
    Note over Host: Retain entry (server, URI)

    opt User approval required
        Host->>User: Request approval for this skill and manifest
        User-->>Host: Approve
    end

    Host->>Server: resources/read (SKILL.md URI)
    Server-->>Host: SKILL.md content
    Host->>Host: Verify byte size, digest, and frontmatter
    Host->>Model: Load verified instructions with server origin

    loop Supporting files requested while the skill is active
        Model->>Host: Read a supporting file
        Host->>Host: Resolve URI within the retained manifest
        Host->>Server: resources/read (file URI)
        Server-->>Host: File content
        Host->>Host: Verify byte size and digest
        Host->>Model: Verified content with server origin
    end
```

A skill with a known URI can be loaded without listing. The host can reuse an
entry returned by `skills/list`; otherwise, it calls `skills/get`. An unlisted
skill may still exist, but a URI the server does not serve returns `-32602`
(Invalid params) and the host stops loading. All skill reads go to the
originating server.

If lookup fails, approval is denied, or verification fails, the host does not load
or use the content. Recovering from a changed manifest requires refreshing the
entry and obtaining any required approval again, as described in
[Integrity and Verification](#integrity-and-verification).
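
The host's part of this flow can be sketched as below. `send`, `approve`, and
`verify` are hypothetical callbacks: `send` is bound to the originating server and
returns a full JSON-RPC response, `approve` asks the user when required, and
`verify` checks size, digest, and frontmatter. Reading `SKILL.md` from the first
`text` content item is an assumption.

```python
from typing import Callable, Tuple


class LoadError(Exception):
    """Hypothetical error: the skill must not be loaded or used."""


def request(send: Callable[[str, dict], dict], method: str, uri: str) -> dict:
    """Send a URI-based request and stop on any JSON-RPC error."""
    response = send(method, {"uri": uri})
    if "error" in response:
        raise LoadError(f"{method} failed with code {response['error']['code']}")
    return response["result"]


def load_skill(
    send: Callable[[str, dict], dict],
    listed: dict,
    approve: Callable[[dict], bool],
    verify: Callable[[dict, str], bool],
    uri: str,
) -> Tuple[dict, str]:
    """Hypothetical loader: return the retained entry and verified text."""
    entry = listed.get(uri)  # Reuse an entry from skills/list when present.
    if entry is None:
        entry = request(send, "skills/get", uri)["skill"]
    # Approval binds to the manifest, so it happens before any file is read.
    if not approve(entry):
        raise LoadError("approval denied")
    # Assumption: SKILL.md arrives as the first text content item.
    text = request(send, "resources/read", uri)["contents"][0]["text"]
    if not verify(entry, text):
        raise LoadError("verification failed")
    return entry, text
```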

## Integrity and Verification

While acting on a skill, the host retains the entry used to load it. This period
extends at least until the skill's `SKILL.md` leaves model context. For skills
with a manifest, hosts **MUST**:

1. Restrict file reads to URIs in the retained manifest.
2. Verify each file's raw byte size and SHA-256 digest before use.
3. Parse `SKILL.md` frontmatter and compare it field-by-field with the entry's
   `frontmatter`.
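
These three steps can be sketched as follows. All function names are
hypothetical, YAML parsing is left to the caller, and recovering raw bytes by
UTF-8 encoding `text` content is an assumption.

```python
import base64
import hashlib


class VerificationError(Exception):
    """Hypothetical error: the content must not be used."""


def manifest_record(entry: dict, uri: str) -> dict:
    """Step 1: call before reading; refuse URIs outside the retained manifest."""
    for record in entry["resources"]:
        if record["uri"] == uri:
            return record
    raise VerificationError(f"not in manifest: {uri}")


def verify_content(record: dict, content: dict) -> bytes:
    """Step 2: check the byte size and SHA-256 digest of one content item."""
    if "text" in content:
        data = content["text"].encode("utf-8")  # Assumption: text is UTF-8.
    else:
        data = base64.b64decode(content["blob"])  # Binary content is base64.
    if len(data) != record["size"]:
        raise VerificationError("size mismatch")
    if "sha256:" + hashlib.sha256(data).hexdigest() != record["digest"]:
        raise VerificationError("digest mismatch")
    return data


def verify_frontmatter(entry: dict, parsed: dict) -> None:
    """Step 3: compare fields in both directions so extra fields also fail."""
    expected = entry["frontmatter"]
    for key in expected.keys() | parsed.keys():
        if key not in expected or key not in parsed or expected[key] != parsed[key]:
            raise VerificationError(f"frontmatter mismatch: {key}")
```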

Hosts **MUST NOT** use content that fails verification. To recover from stale
metadata, the host refreshes the entry with `skills/get`. Persisted approval
**MUST** bind to the complete set of file URIs and digests. A changed, added, or
removed file revokes that approval; the host **MUST** obtain approval again
before loading or executing the skill.
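
One way to bind approval to the manifest is to store the full set of URI and
digest pairs as part of the approval key. `ApprovalStore` is a hypothetical
in-memory stand-in for persistent storage, and never persisting approval for
`"dynamic"` entries is a conservative assumption.

```python
class ApprovalStore:
    """Hypothetical store: any manifest change produces a different key."""

    def __init__(self) -> None:
        self._approved = set()

    @staticmethod
    def _key(server: str, entry: dict) -> tuple:
        # A frozenset ignores file order but captures every URI and digest.
        files = frozenset((r["uri"], r["digest"]) for r in entry["resources"])
        return (server, entry["uri"], files)

    def approve(self, server: str, entry: dict) -> None:
        # Assumption: approval for dynamic entries is never persisted.
        if entry["resources"] != "dynamic":
            self._approved.add(self._key(server, entry))

    def is_approved(self, server: str, entry: dict) -> bool:
        if entry["resources"] == "dynamic":
            return False
        return self._key(server, entry) in self._approved
```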

Hosts **SHOULD** cache verified content on demand. Disk caches **MUST** either
keep files immutable and protected from modification by the model, its tools, and
other users, or verify cached bytes on every access. Hosts **MUST** exclude cached
files from filesystem-skill discovery paths and preserve their MCP origin,
including after a restart.
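
A sketch of the verify-on-access option. `VerifyingCache` and its file naming
scheme are hypothetical, and the cache root is assumed to sit outside every
filesystem-skill discovery path.

```python
import hashlib
import json
import tempfile
from pathlib import Path
from typing import Optional


class VerifyingCache:
    """Hypothetical disk cache that re-verifies bytes on every read."""

    def __init__(self, root: Path) -> None:
        self.root = root  # Assumption: outside skill discovery paths.

    def path_for(self, server: str, uri: str) -> Path:
        # The file name depends on both server and URI, so lookups need the origin.
        key = json.dumps([server, uri]).encode("utf-8")
        return self.root / hashlib.sha256(key).hexdigest()

    def put(self, server: str, uri: str, verified: bytes) -> None:
        self.path_for(server, uri).write_bytes(verified)

    def get(self, server: str, record: dict) -> Optional[bytes]:
        """Return cached bytes only if they still match the manifest record."""
        try:
            data = self.path_for(server, record["uri"]).read_bytes()
        except FileNotFoundError:
            return None
        digest = "sha256:" + hashlib.sha256(data).hexdigest()
        if len(data) != record["size"] or digest != record["digest"]:
            return None  # Treat modified or stale bytes as a cache miss.
        return data


cache = VerifyingCache(Path(tempfile.mkdtemp()))
```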

> [!NOTE]
>
> Digests establish consistency with the server's manifest, not trust in its
> content. For generated content without stable digests, an entry uses
> `"resources": "dynamic"`. Hosts **MAY** decline these skills. If accepted,
> hosts **MUST** still verify frontmatter and **MUST NOT** treat persisted
> approval as covering arbitrary future content.

## Implementation Requirements

### Servers

Servers **MUST**:

* Serve valid Agent Skills and implement the declared methods, including base
  Resources support.
* Preserve all frontmatter fields and publish complete manifests computed from
  the bytes served, unless the skill's resources are declared `"dynamic"`.
* Support direct lookup independently of listing. Each skill entry is atomic;
  its manifest **MUST NOT** be split across pages.
* Support every directory in the served skill namespaces when declaring
  `directoryRead: true`.
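
Paginating over whole entries keeps each manifest on a single page. In this
sketch, `list_page`, the page size, and the offset-based cursor format are
assumptions; clients pass the cursor back without interpreting it.

```python
from typing import Optional


def list_page(entries: list, cursor: Optional[str], page_size: int = 2) -> dict:
    """Hypothetical helper: build one skills/list result from whole entries."""
    start = int(cursor) if cursor is not None else 0  # Assumed cursor format.
    end = start + page_size
    result = {
        "resultType": "complete",
        # Slicing the entry list never splits an entry's manifest.
        "skills": entries[start:end],
        "ttlMs": 300000,
        "cacheScope": "public",
    }
    if end < len(entries):
        result["nextCursor"] = str(end)
    return result
```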

Servers **SHOULD NOT** exceed **512 files or 16 MiB per skill**, including
`SKILL.md`. Hosts **MUST** support skills up to these limits and **MAY** support
larger skills.
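
Both limits can be checked from the manifest alone, without retrieving any file.
`within_limits` is a hypothetical helper that treats the limits as inclusive.

```python
MAX_FILES = 512
MAX_BYTES = 16 * 1024 * 1024  # 16 MiB = 16,777,216 bytes


def within_limits(manifest: list) -> bool:
    """Hypothetical helper: the manifest already includes SKILL.md."""
    total_bytes = sum(record["size"] for record in manifest)
    return len(manifest) <= MAX_FILES and total_bytes <= MAX_BYTES
```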

### Security Considerations

Hosts **MUST**:

* Prevent skills with the same name from silently replacing one another.
* Tag loaded content with its originating server and bind resource reads to that
  server using a host-assigned label. Cross-server reads require explicit
  per-call approval naming both servers.
* Treat skill content as untrusted input. Host-side code execution and permission
  grants such as `allowed-tools` require explicit per-skill user approval.
* Obtain fresh user consent before activating a nested skill. Reading its
  `SKILL.md` as supporting content does not activate it or its frontmatter.
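
The origin-binding rule above can be sketched as a gate in front of every read.
`authorize_read`, the `ask_user` callback, and the prompt wording are
hypothetical; server labels are assumed to be assigned by the host.

```python
from typing import Callable


def authorize_read(
    origin: str, target: str, uri: str, ask_user: Callable[[str], bool]
) -> bool:
    """Hypothetical gate: `origin` and `target` are host-assigned labels."""
    if target == origin:
        return True  # Same server; manifest checks still apply separately.
    # Cross-server read: ask on every call, name both servers, store nothing.
    return ask_user(
        f"Allow a skill from '{origin}' to read {uri} from '{target}'?"
    )
```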

See the [security requirements](https://github.com/modelcontextprotocol/ext-skills/blob/main/specification/beta/skills.mdx#security-considerations)
for the full approval, origin, and cache rules.

## Error Handling

| Condition | Handling |
| - | - |
| Unknown skill or file, or invalid directory URI | JSON-RPC `-32602` (Invalid params). |
| Internal server failure | JSON-RPC `-32603` (Internal error). |
| Digest, size, frontmatter, or manifest mismatch | Host rejects content and refreshes the entry. |

Verification failures are host-side conditions rather than protocol errors.
They are handled as described in [Integrity and Verification](#integrity-and-verification).
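
A server-side sketch of the two protocol errors in the table. `UnknownResource`,
`dispatch`, and the message strings are hypothetical.

```python
from typing import Callable


class UnknownResource(Exception):
    """Hypothetical error: unknown skill or file, or invalid directory URI."""


def dispatch(request: dict, handler: Callable[[dict], dict]) -> dict:
    """Run a handler and map failures to JSON-RPC error codes."""
    response = {"jsonrpc": "2.0", "id": request["id"]}
    try:
        response["result"] = handler(request.get("params", {}))
    except UnknownResource as exc:
        response["error"] = {"code": -32602, "message": str(exc)}
    except Exception:
        # Return a generic message so internal details are not exposed.
        response["error"] = {"code": -32603, "message": "Internal error"}
    return response
```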

## Client Support

See the [client matrix](/extensions/client-matrix) for Skills support and links
to implementation documentation.

## Specification

The full specification is in the [ext-skills repository](https://github.com/modelcontextprotocol/ext-skills/blob/main/specification/beta/skills.mdx).
Development is coordinated by the [Skills Over MCP Working Group](/community/working-groups/skills-over-mcp).